---
name: brand-guidelines
description: Applies Anthropic's official brand colors and typography to any artifact that may benefit from Anthropic's look and feel. Use it when brand colors, style guidelines, visual formatting, or company design standards apply.
license: Complete terms in LICENSE.txt
---

# Anthropic Brand Styling

## Overview

Use this skill to access Anthropic's official brand identity and style resources.

**Keywords**: branding, corporate identity, visual identity, post-processing, styling, brand colors, typography, Anthropic brand, visual formatting, visual design

## Brand Guidelines

### Colors

**Main Colors:**

- Dark: `#141413` - Primary text and dark backgrounds
- Light: `#faf9f5` - Light backgrounds and text on dark
- Mid Gray: `#b0aea5` - Secondary elements
- Light Gray: `#e8e6dc` - Subtle backgrounds

**Accent Colors:**

- Orange: `#d97757` - Primary accent
- Blue: `#6a9bcc` - Secondary accent
- Green: `#788c5d` - Tertiary accent
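
One way to avoid retyping hex values is to keep the palette in a single lookup table. The minimal sketch below uses the hex values listed above; the dictionary names, the snake_case keys, and the `brand_color` helper are hypothetical.

```python
# Hex values are the brand colors; the names and keys are hypothetical.
MAIN_COLORS = {
    "dark": "#141413",        # primary text and dark backgrounds
    "light": "#faf9f5",       # light backgrounds and text on dark
    "mid_gray": "#b0aea5",    # secondary elements
    "light_gray": "#e8e6dc",  # subtle backgrounds
}

ACCENT_COLORS = {
    "orange": "#d97757",  # primary accent
    "blue": "#6a9bcc",    # secondary accent
    "green": "#788c5d",   # tertiary accent
}


def brand_color(name: str) -> str:
    """Hypothetical helper: return the hex value for a palette name."""
    palette = {**MAIN_COLORS, **ACCENT_COLORS}
    if name not in palette:
        raise ValueError(f"not a brand color: {name!r}")
    return palette[name]


print(brand_color("orange"))  # prints #d97757
```

Rejecting unknown names makes an off-brand color fail loudly instead of slipping into the output.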

### Typography

- **Headings**: Poppins (with Arial fallback)
- **Body Text**: Lora (with Georgia fallback)
- **Note**: Pre-install Poppins and Lora in your environment for best results

## Features

### Smart Font Application

- Applies Poppins font to headings (24pt and larger)
- Applies Lora font to body text
- Automatically falls back to Arial (headings) or Georgia (body) if the brand fonts are unavailable
- Keeps text readable on systems that lack the brand fonts
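
These rules can be sketched as a small decision function. The sketch assumes that any text smaller than 24pt counts as body text and that the caller already knows which font families are installed; `pick_font` and its parameters are hypothetical names.

```python
HEADING_MIN_PT = 24  # text at this size or larger is a heading


def pick_font(size_pt: float, installed: set[str]) -> str:
    """Hypothetical helper: choose a font family for text of a given size."""
    if size_pt >= HEADING_MIN_PT:
        preferred, fallback = "Poppins", "Arial"
    else:
        # Assumption: everything below the threshold is body text.
        preferred, fallback = "Lora", "Georgia"
    return preferred if preferred in installed else fallback


fonts = {"Poppins", "Arial", "Georgia"}  # example system without Lora
print(pick_font(32, fonts))  # prints Poppins
print(pick_font(14, fonts))  # prints Georgia
```

Each role falls back independently, so a system with only one of the two brand fonts still uses it where it applies.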

### Text Styling

- Headings (24pt+): Poppins font
- Body text: Lora font
- Text color: chosen from the background (Dark text on light backgrounds, Light text on dark backgrounds)
- Preserves text hierarchy and formatting
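
How a background is judged light or dark is left open here. One plausible approach, assumed for this sketch, is to compute the WCAG contrast ratio of both brand text colors against the background and keep the higher one. All function names are hypothetical.

```python
DARK, LIGHT = "#141413", "#faf9f5"


def relative_luminance(hex_color: str) -> float:
    """WCAG relative luminance of an sRGB color written as #rrggbb."""
    digits = hex_color.lstrip("#")
    linear = []
    for i in (0, 2, 4):
        c = int(digits[i:i + 2], 16) / 255
        # Undo the sRGB transfer curve to get a linear channel value.
        linear.append(c / 12.92 if c <= 0.04045 else ((c + 0.055) / 1.055) ** 2.4)
    r, g, b = linear
    return 0.2126 * r + 0.7152 * g + 0.0722 * b


def contrast_ratio(a: str, b: str) -> float:
    """WCAG contrast ratio, from 1 (identical) to 21 (black on white)."""
    darker, lighter = sorted((relative_luminance(a), relative_luminance(b)))
    return (lighter + 0.05) / (darker + 0.05)


def text_color_for(background: str) -> str:
    """Assumption: the brand text color with the higher contrast wins."""
    return max((DARK, LIGHT), key=lambda c: contrast_ratio(c, background))


print(text_color_for("#e8e6dc"))  # prints #141413 (Dark on Light Gray)
print(text_color_for("#141413"))  # prints #faf9f5 (Light on Dark)
```

Under this rule, all three accent colors receive Dark text when used as backgrounds.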

### Shape and Accent Colors

- Applies accent colors to non-text shapes
- Cycles through the orange, blue, and green accents
- Adds visual variety while staying within the brand palette
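
A minimal sketch of the rotation, assuming accents repeat in primary, secondary, tertiary order and that text shapes do not consume a slot in the cycle. The `Shape` class is a hypothetical stand-in for a real shape object, and `assign_accents` is a hypothetical name.

```python
from dataclasses import dataclass
from itertools import cycle

# Assumption: order follows primary, secondary, tertiary accent.
ACCENTS = ("#d97757", "#6a9bcc", "#788c5d")  # orange, blue, green


@dataclass
class Shape:
    """Hypothetical stand-in for a shape on a slide."""
    name: str
    has_text: bool


def assign_accents(shapes: list[Shape]) -> dict[str, str]:
    """Map each non-text shape name to the next accent in the cycle."""
    non_text = [s.name for s in shapes if not s.has_text]
    # zip stops at the end of non_text, so the infinite cycle is safe.
    return dict(zip(non_text, cycle(ACCENTS)))


slide = [Shape("bar", False), Shape("title", True), Shape("dot", False)]
print(assign_accents(slide))  # prints {'bar': '#d97757', 'dot': '#6a9bcc'}
```

Because the cycle is rebuilt on every call, calling the helper once per slide starts each slide with the primary accent.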

## Technical Details

### Font Management

- Uses system-installed Poppins and Lora fonts when available
- Provides automatic fallback to Arial (headings) and Georgia (body)
- Requires no font installation, because the fallbacks cover systems without the brand fonts
- Matches the brand most closely when Poppins and Lora are pre-installed in your environment
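
Choosing between a brand font and its fallback requires knowing what is installed. This sketch assumes a system with fontconfig, where `fc-list : family` prints one font family per line with alternate names separated by commas; other platforms would need a different lookup. The helper names are hypothetical.

```python
import shutil
import subprocess


def parse_families(output: str) -> set[str]:
    """Collect family names from lines such as 'Poppins,Poppins Medium'."""
    return {
        name.strip()
        for line in output.splitlines()
        for name in line.split(",")
        if name.strip()
    }


def installed_families() -> set[str]:
    """Assumption: fontconfig is the source of truth for installed fonts."""
    if shutil.which("fc-list") is None:
        return set()  # no fontconfig, so report nothing as installed
    result = subprocess.run(
        ["fc-list", ":", "family"], capture_output=True, text=True
    )
    return parse_families(result.stdout) if result.returncode == 0 else set()


def missing_brand_fonts(families: set[str]) -> list[str]:
    """Return the brand fonts that would be replaced by a fallback."""
    return [font for font in ("Poppins", "Lora") if font not in families]
```

Calling `missing_brand_fonts(installed_families())` describes only the machine that generates the file; the machine that opens it may have different fonts.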

### Color Application

- Uses RGB color values for precise brand matching
- Applies colors via python-pptx's `RGBColor` class
- Specifies the same color values regardless of the system that opens the file
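
`RGBColor` takes three integers from 0 to 255, so the hex values need converting first. A minimal sketch, assuming `run` is a python-pptx text run and `shape` is an autoshape that supports fills; the three helper names are hypothetical.

```python
def hex_to_rgb(hex_color: str) -> tuple[int, int, int]:
    """Convert '#rrggbb' to a tuple of 0-255 integers."""
    digits = hex_color.lstrip("#")
    if len(digits) != 6:
        raise ValueError(f"expected #rrggbb, got {hex_color!r}")
    return int(digits[0:2], 16), int(digits[2:4], 16), int(digits[4:6], 16)


def color_text(run, hex_color: str) -> None:
    """Assumption: run is a python-pptx text run."""
    # Local import keeps hex_to_rgb usable without python-pptx installed.
    from pptx.dml.color import RGBColor

    run.font.color.rgb = RGBColor(*hex_to_rgb(hex_color))


def fill_shape(shape, hex_color: str) -> None:
    """Assumption: shape is a python-pptx autoshape."""
    from pptx.dml.color import RGBColor

    shape.fill.solid()  # a solid fill must be set before its color
    shape.fill.fore_color.rgb = RGBColor(*hex_to_rgb(hex_color))


print(hex_to_rgb("#d97757"))  # prints (217, 119, 87)
```

Setting `.rgb` stores an explicit value rather than a theme reference, so the color does not change if the presentation theme does.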
